# Knowledge-wiki quickstart: agent guidance

This directory is a Managed Agents quickstart: it distills a real M&A data
room into a knowledge wiki (a versioned memory store) in one dynamic
workflow run, then queries that wiki. The runnable artifact is
`distill_documents_into_knowledge_wiki.ipynb`. `prompts/` holds the prompts
for the consolidation agents, the lead agent, and the baseline analyst;
`utilities.py` holds the notebook's functions. Everything else exists to set
that notebook up.

When a user asks you to walk them through setting this quickstart up,
read `skill.md` in this directory and follow it step by step. Do not
improvise the setup: the SDK version, the SEC user-agent, and the fetch
order all matter.

The notebook is the source of truth and is edited directly. If you are editing
this folder to commit a change, leave the notebook's saved outputs alone: they
record a real run, so don't regenerate them or hand-edit them to match later
source changes. This rule applies only to commits; a user running the notebook
for themselves can run it normally.
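
One way to confirm that a commit leaves the saved outputs alone is to compare
them between `HEAD` and the staged notebook. This is a minimal sketch, not part
of the quickstart: the helper names are hypothetical, and it assumes `git` is
on the `PATH`, the notebook is already tracked, the file uses the nbformat 4
layout (a top-level `cells` list), and you run it from this directory.

```python
import json
import subprocess

NOTEBOOK = "distill_documents_into_knowledge_wiki.ipynb"


def saved_outputs(notebook_json: str) -> list:
    """Hypothetical helper: non-empty outputs of code cells, in order."""
    # Assumes nbformat 4, where cells live in a top-level "cells" list.
    cells = json.loads(notebook_json)["cells"]
    return [
        cell["outputs"]
        for cell in cells
        if cell.get("cell_type") == "code" and cell.get("outputs")
    ]


def outputs_unchanged(before: str, after: str) -> bool:
    """Hypothetical helper: True if both versions hold identical outputs."""
    return saved_outputs(before) == saved_outputs(after)


def git_show(spec: str) -> str:
    """Hypothetical helper: return the contents of a git object as text."""
    result = subprocess.run(
        ["git", "show", spec], check=True, capture_output=True, encoding="utf-8"
    )
    return result.stdout


def staged_outputs_match_head() -> bool:
    """Hypothetical helper: compare the committed and staged notebooks."""
    # "HEAD:./path" is the last commit; ":./path" is the staged (index) copy.
    # Both paths resolve relative to the current directory.
    return outputs_unchanged(
        git_show(f"HEAD:./{NOTEBOOK}"), git_show(f":./{NOTEBOOK}")
    )
```

Call `staged_outputs_match_head()` after staging and before committing. Edits
to cell source and new cells without outputs pass; regenerated, hand-edited,
or cleared outputs return `False`, as does deleting a cell that had outputs.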
