# Knowledge wiki with a dynamic workflow

*A knowledge wiki for agentic retrieval that keeps its sources and its conflicts. For developers whose agents answer repeated questions over a slow-changing set of documents. A tutorial: run it top to bottom once on the worked example, then point it at your own corpus.*

![How it works: build the wiki, then ask it read-only.](assets/wiki_how_it_works.png)

This quickstart reads a corpus **once** into a knowledge wiki (plain markdown in a Claude Managed Agents memory store), then answers questions from the wiki. Provenance sits on every fact, conflicts between documents stay conflicts, and superseded figures stay superseded.
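
A minimal sketch of those three rules as a data structure. The `Fact` record, the `render` helper, the bullet layout and every value and file name in it are hypothetical; the wiki's real pages are written by the agents and may look different.

```python
from dataclasses import dataclass


@dataclass
class Fact:
    # Hypothetical record shape, for illustration only.
    metric: str
    value: str
    source: str              # provenance: the document the value came from
    superseded_by: str = ""  # source of the newer figure, if there is one


def render(facts: list[Fact]) -> str:
    """Render facts as markdown bullets without dropping or merging any."""
    lines = []
    for fact in facts:
        # Values still in force for this metric; more than one is a conflict.
        current = {f.value for f in facts
                   if f.metric == fact.metric and not f.superseded_by}
        if fact.superseded_by:
            note = f" (superseded by {fact.superseded_by})"
        elif len(current) > 1:
            note = " (conflict)"
        else:
            note = ""
        lines.append(f"- {fact.metric}: {fact.value} [{fact.source}]{note}")
    return "\n".join(lines)


# Placeholder values and file names, not taken from the worked example.
facts = [
    Fact("headcount", "100", "doc_a.txt"),
    Fact("headcount", "120", "doc_b.txt"),
    Fact("offer price", "10", "doc_c.txt", superseded_by="doc_d.txt"),
    Fact("offer price", "12", "doc_d.txt"),
]
print(render(facts))
```

Nothing is averaged or deleted here: both headcount figures survive with their sources, and the old offer price stays visible but is marked as replaced.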

When agents search raw documents, every question starts from scratch, and facts that span documents aren't in any single passage. With the wiki, a small model scores within a point of a larger model searching the raw documents, at about 1/15 of the price per answer. It also scores about 3 points better than it does when it searches the documents itself. Building the wiki is a one-time cost of about $19 on the benchmark's average (the run recorded in the notebook cost about $16). On the benchmark's figures, it pays for itself after about 240 questions compared with that larger model. The notebook measures these costs on your own run.
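
The payback figure is the build cost divided by the saving per question. A rough sketch, assuming a raw-documents price of $0.085 per answer: that number is back-solved from the $19, 1/15 and 240 figures, not measured, and `break_even_questions` is a hypothetical helper.

```python
import math


def break_even_questions(build_cost: float, price_raw: float, price_wiki: float) -> int:
    """Questions needed before the per-answer saving covers the one-time build."""
    saving = price_raw - price_wiki
    if saving <= 0:
        raise ValueError("the wiki answer is not cheaper, so the build never pays back")
    return math.ceil(build_cost / saving)


price_raw = 0.085            # assumed, back-solved; use your own run's measurement
price_wiki = price_raw / 15  # about 1/15 of the price per answer

print(break_even_questions(19.0, price_raw, price_wiki))  # 240
print(break_even_questions(16.0, price_raw, price_wiki))  # 202
```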

The build is one Managed Agents session running one **dynamic workflow**, described in one message.

The pattern fits any slow-changing corpus that agents query repeatedly: M&A due diligence (the worked example), legal discovery, support over product docs.

**Just reading?** Every cell in the notebook ships with the real output from the recorded run. You can read it top to bottom as a worked case study without running anything.

## The corpus

The worked example is a real, completed take-private deal, built from public SEC filings fetched live from EDGAR. The filings themselves are not included in this folder. Two small files, marked as synthetic, stand in for internal documents; one gives an EBITDA estimate on a different basis from the company's reported figure, so you can watch the wiki keep the two apart.

To build from your own documents, set `COOKBOOK_DOCS` to a folder of provenance-stamped `.txt` files; `kw.normalize_any` converts PDFs, Word, Excel, PowerPoint and email to text. Office files from a counterparty are untrusted input: convert them in a container or on a machine you don't mind exposing to a malformed file, or convert them to text first with a tool you trust.
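
A small preflight sketch for your own folder, to run before you set `COOKBOOK_DOCS` to it. Both helpers are hypothetical, and it checks file extensions at the folder's top level only, not the provenance stamps.

```python
from pathlib import Path


def needs_conversion(folder: Path) -> list[str]:
    """Names of files in the folder that are not .txt yet (hypothetical helper)."""
    return sorted(p.name for p in folder.iterdir()
                  if p.is_file() and p.suffix.lower() != ".txt")


def use_own_docs(folder: Path) -> str:
    """Return the path for COOKBOOK_DOCS once every file is text (hypothetical helper)."""
    pending = needs_conversion(folder)
    if pending:
        raise ValueError(f"convert these to text first: {pending}")
    return str(folder.resolve())
```

For example, `use_own_docs(Path("my_docs"))` (a placeholder folder name) refuses to return the path while a PDF or Office file is still in the folder.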

## What's inside

| file | what it is |
| --- | --- |
| `distill_documents_into_knowledge_wiki.ipynb` | the notebook: run top to bottom |
| `prompts/` | the consolidation method (`analyzer_system.md`, `organizer_system.md`, each ending in an instructions block the notebook fills when it creates the agents), the lead agent's prompt (`lead_system.md`, with the run's standing rules and the report's shape) and the baseline analyst's prompt (`baseline_system.md`) |
| `utilities.py` | the notebook's functions: uploads, session exports, following and stopping a workflow run, checks on what ran, memory-store copies and exports, pricing |
| `build_manifest.py` | queries SEC EDGAR, writes the size-tiered document manifests (`manifest_core.json`, the default tier, is a fixed list that ships here) |
| `fetch_data_room.py` | downloads the filings for a tier and converts them to provenance-stamped text |
| `fetch_real_deck.py` | downloads a real board deck (scanned slides from 13E-3 exhibits) into a PDF |
| `make_analyst_docx.py` | generates the Word analyst note, marked as synthetic |
| `example_data/` | the synthetic companions (analyst note, vendor CSV) |
| `requirements.txt` | the Python packages the notebook and scripts need |

## How it works

1. **Build the wiki.** A workflow run gives each batch of documents to an extractor. A resolver then works through the top gaps the extractors flagged. Consolidation follows: analyzers check what was filed against the documents, and an organizer tidies the whole wiki.
2. **Ask it.** Your agents mount the wiki read-only, one session per question, and cite every fact.
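
The order of those stages can be sketched locally with plain functions standing in for the agents. This is not the Managed Agents API. The function names and the sample batches are placeholders.

```python
from types import MappingProxyType


def build_wiki(batches, extract, resolve, analyze, organize):
    """Run hypothetical stage callables in build order; return a read-only view."""
    wiki: dict[str, str] = {}  # page name -> markdown text
    docs = [doc for batch in batches for doc in batch]

    gaps = []
    for batch in batches:
        gaps.extend(extract(batch, wiki))      # extractors file facts and flag gaps
    resolve(gaps, docs, wiki)                  # a resolver works the top gaps
    analyze(docs, wiki)                        # check filings against the documents
    organize(wiki)                             # tidy the whole wiki
    return MappingProxyType(wiki)              # stands in for the read-only mount


trace = []


def extract(batch, wiki):
    # Stub extractor: writes one page per document and flags the same gap each time.
    trace.append("extract")
    for name in batch:
        wiki[name] = f"facts from {name}"
    return ["closing date missing"]


wiki = build_wiki(
    [["a.txt", "b.txt"], ["c.txt"]],
    extract,
    lambda gaps, docs, wiki: trace.append("resolve"),
    lambda docs, wiki: trace.append("analyze"),
    lambda wiki: trace.append("organize"),
)
print(trace)  # ['extract', 'extract', 'resolve', 'analyze', 'organize']
```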

The notebook also checks what ran against the platform's records, measures what a question costs with the wiki and without it, and points to the dreaming cookbook for keeping the wiki current from your agents' transcripts.

## Access

Everything runs on **Managed Agents** (beta), which provides the memory stores, agents, sessions and dynamic workflows. It is enabled by default for API organizations, and the SDK sends the beta headers. If `client.beta.agents.create` returns a permission error, ask your organization's admin. The notebook needs Python 3.11 or later and the public `anthropic` Python SDK, version 2.0 or later, which `requirements.txt` installs.
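
A quick way to check both version requirements before you start. The `problems` helper is hypothetical, and it assumes the SDK's version string starts with a plain integer major version.

```python
import sys
from importlib.metadata import PackageNotFoundError, version


def problems(python: tuple[int, int], sdk: str) -> list[str]:
    """List unmet requirements; an empty sdk string means it is not installed."""
    found = []
    if python < (3, 11):
        found.append("Python 3.11 or later is required")
    if not sdk:
        found.append("anthropic is not installed")
    elif int(sdk.split(".")[0]) < 2:  # assumes a "major.minor..." version string
        found.append(f"anthropic {sdk} is older than 2.0")
    return found


try:
    installed = version("anthropic")
except PackageNotFoundError:
    installed = ""

for problem in problems(sys.version_info[:2], installed):
    print(problem)
```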

## Quickstart

The fastest path is to let Claude drive the setup:

```bash
cd managed-agents/knowledge-wiki
claude "walk me through setting up the knowledge-wiki quickstart"
```

Or follow the steps by hand, from `managed-agents/knowledge-wiki`:

```bash
pip install -r requirements.txt

export EDGAR_USER_AGENT="your-name your-email"   # SEC asks for a contact

# All five manifests ship with the folder. build_manifest.py is an optional refresh from EDGAR that
# rewrites the quickstart, mini, standard and full manifests (never core); run it before fetching, not after.
python3 fetch_data_room.py --tier=core   # 8 filings, 2.8 MB text: the recorded run (or --tier=quickstart)
python3 fetch_real_deck.py               # optional: 6 slides of a real board deck (~1 MB) for the normalize step
python3 make_analyst_docx.py             # optional: regenerates example_data/analyst_note.docx, which ships here

jupyter lab distill_documents_into_knowledge_wiki.ipynb
```

Authentication follows the standard Anthropic credential chain. Construct the client with no credential arguments and it picks up whichever of `ANTHROPIC_API_KEY` (in the environment or a `.env` file here), an `ant auth login` profile (the [`ant` CLI](https://platform.claude.com/docs/en/cli-sdks-libraries/cli/authentication), version 2.0 or later), or Workload Identity Federation applies to you.
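
A minimal sketch of the no-argument client, plus a check for where an API key is visible. `api_key_source` and `make_client` are hypothetical helpers. The check does not load `.env`, and it does not look at `ant` profiles or Workload Identity Federation.

```python
import os
from pathlib import Path


def api_key_source(folder: Path = Path(".")) -> str:
    """Report where ANTHROPIC_API_KEY is visible, without printing the key."""
    if os.environ.get("ANTHROPIC_API_KEY"):
        return "environment"
    dotenv = folder / ".env"
    if dotenv.is_file() and any(line.startswith("ANTHROPIC_API_KEY=")
                                for line in dotenv.read_text().splitlines()):
        return ".env"
    return "none"  # a login profile or federation may still apply


def make_client():
    import anthropic  # imported here so the check above runs without the SDK

    return anthropic.Anthropic()  # no credential arguments


print(api_key_source())
```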

Run records go to a new folder, readable only by you, under your system's temporary directory (`/tmp/knowledge_wiki-<uid>/runs/` on Linux). Most systems clear that directory when the machine restarts, so set `COOKBOOK_RECORDS_DIR` to keep the records somewhere lasting.
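
One way that lookup could work on Linux, as a sketch rather than the code in `utilities.py`. The helper name is hypothetical.

```python
import os
import tempfile
from pathlib import Path


def records_root() -> Path:
    """The override if set, otherwise a per-user folder in the temp directory."""
    override = os.environ.get("COOKBOOK_RECORDS_DIR")
    if override:
        return Path(override)
    return Path(tempfile.gettempdir()) / f"knowledge_wiki-{os.getuid()}" / "runs"


print(records_root())
```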

## Cost and tier expectations

- The recorded run on the default `core` tier (8 filings, 2.8 MB of text) took 23 minutes and cost about $16 at list price.
- It used the default models: Claude Haiku 5.5 for the agents that read, Claude Sonnet 5.5 for the lead agent and the raw-documents baseline.
- Only `core` was recorded. For any other tier or your own folder, the notebook prints a list-price estimate before it builds and stops if that is over your budget. Your run will vary with model, corpus and current pricing.
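
For a ballpark before you open the notebook, you can scale the recorded run by text size. This sketch is not the notebook's estimator: it assumes cost grows linearly with bytes, uses the default models, and reads 2.8 MB as 2,800,000 bytes. Both helpers are hypothetical.

```python
from pathlib import Path

RECORDED_COST = 16.0        # USD, the recorded core run at list price
RECORDED_BYTES = 2_800_000  # 2.8 MB of text, assuming decimal megabytes


def rough_estimate(total_bytes: int) -> float:
    """Assumes build cost is proportional to the amount of text."""
    return RECORDED_COST * total_bytes / RECORDED_BYTES


def check_budget(folder: Path, budget: float) -> float:
    """Return the estimate for a folder of .txt files, or stop if it is over budget."""
    estimate = rough_estimate(sum(p.stat().st_size for p in folder.glob("*.txt")))
    if estimate > budget:
        raise RuntimeError(f"estimate ${estimate:.2f} is over budget ${budget:.2f}")
    return estimate


print(rough_estimate(5_600_000))  # 32.0
```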

The other tiers:

- `quickstart`: 8 short filings around the deal.
- `mini`: 26 filings, less text than `core`.
- `standard`: 37 filings.
- `full`: all 42 filings from the deal window, which does not include `core`'s FY2022 annual report.

Empty `data_room/docs` before you fetch a different tier: the build reads whatever is in the folder, and the fetch script stops if it finds another tier's files there.
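
A cautious sketch for clearing the folder, assuming it holds files only at the top level. `clear_docs` and its `dry_run` parameter are hypothetical; by default it lists what it would delete and removes nothing.

```python
from pathlib import Path


def clear_docs(folder: Path = Path("data_room/docs"), dry_run: bool = True) -> list[str]:
    """List the folder's files, deleting them only when dry_run is False."""
    if not folder.is_dir():
        return []
    files = sorted(p for p in folder.iterdir() if p.is_file())  # assumes a flat folder
    if not dry_run:
        for path in files:
            path.unlink()
    return [path.name for path in files]


print(clear_docs())  # review this list, then call clear_docs(dry_run=False)
```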

## Known limits

- **File size:** a file in the memory store is capped at 100 KB. On a larger corpus, the main company's entity page and the red-flags file (`escalations.md`) reach that cap sooner and have to be split into linked files.
- **Shared pages:** agents write straight onto shared pages, so they sometimes overwrite each other: about 5% of the lines filed to the busiest entity page lose content. We accept that because a shared page brings figures from different documents together, where agents can flag disagreements.
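
Splitting an oversized page into linked files could look like the sketch below. It keeps each part within 100,000 UTF-8 bytes to fit the 100 KB cap and assumes that all parts sit in the same folder; `split_page`, the `_2.md` naming and the link text are hypothetical, not what the notebook's agents necessarily do.

```python
def split_page(name: str, text: str, cap: int = 100_000) -> dict[str, str]:
    """Split at line boundaries so each part, link included, stays under the cap."""
    budget = cap - 200  # assumed headroom for the trailing link line
    chunks, current, size = [], [], 0
    for line in text.splitlines(keepends=True):
        length = len(line.encode("utf-8"))  # measure bytes, not characters
        if length > budget:
            raise ValueError("a single line is too long to fit in one file")
        if size + length > budget:
            chunks.append("".join(current))
            current, size = [], 0
        current.append(line)
        size += length
    chunks.append("".join(current))

    # Hypothetical naming: the first part keeps the original name.
    stem = name.removesuffix(".md")
    names = [name] + [f"{stem}_{i}.md" for i in range(2, len(chunks) + 1)]
    files = {}
    for i, chunk in enumerate(chunks):
        link = f"\n[Continued]({names[i + 1]})\n" if i + 1 < len(chunks) else ""
        files[names[i]] = chunk + link
    return files


parts = split_page("escalations.md", "- flag\n" * 20_000)  # 140,000 bytes
print(list(parts))  # ['escalations.md', 'escalations_2.md']
```

Keeping the original name on the first part means existing links to the page still resolve.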
