# [SYNTHETIC DOCUMENT — created for this demo, not a real research note]

## Example Capital Research — Flash Note (demo)
**Squarespace (SQSP) — Permira's $44 looks like an opening bid, not a
closing one**
*May 14, 2024*

Permira's $44.00/share all-cash offer values SQSP at an enterprise value of
roughly $6.9B. Founder Anthony Casalena, General Atlantic and Accel are
rolling equity rather than cashing out, which we read as a sign that insiders
see value above the deal price. With the stock having traded above $44 within
the last twelve months, we would not rule out a sweetened price before
closing.

On profitability: we estimate FY2023 Consolidated EBITDA of approximately
$252M on the Credit Agreement definition. That definition permits addbacks
(transaction costs, changes in deferred revenue and other items management
treats as non-recurring) beyond those in the company's own non-GAAP measure.
Squarespace's reported adjusted EBITDA for FY2023 was $235.4M, roughly $17M
below our estimate. Neither figure is
comparable to unlevered free cash flow, the metric the company's advisors
emphasize. Investors comparing leverage math across sources should check
which definition is in play before quoting a multiple.
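
To size how much the definition matters, here is a minimal sketch that
divides the roughly $6.9B enterprise value by each FY2023 EBITDA figure in
this note. It assumes the rounded inputs ($6.9B and ~$252M) can be treated
as exact, so the results are approximate; the constant and function names
are hypothetical, introduced only for illustration.

```python
# All amounts in $M. Assumption: the rounded figures ($6.9B EV, ~$252M
# EBITDA) are treated as exact. All names here are hypothetical.
ENTERPRISE_VALUE_M = 6_900.0
CREDIT_AGREEMENT_EBITDA_M = 252.0  # our estimate, broader addbacks
REPORTED_ADJ_EBITDA_M = 235.4      # company-reported adjusted EBITDA


def ebitda_multiple(amount_m: float, ebitda_m: float) -> float:
    """Return an amount (EV or debt) expressed as turns of EBITDA."""
    if ebitda_m <= 0:
        raise ValueError("multiple is not meaningful for non-positive EBITDA")
    return amount_m / ebitda_m


ev_credit = ebitda_multiple(ENTERPRISE_VALUE_M, CREDIT_AGREEMENT_EBITDA_M)
ev_reported = ebitda_multiple(ENTERPRISE_VALUE_M, REPORTED_ADJ_EBITDA_M)

# The numerator cancels in the ratio of the two multiples, so this relative
# gap depends only on the two EBITDA figures.
relative_gap = CREDIT_AGREEMENT_EBITDA_M / REPORTED_ADJ_EBITDA_M - 1

print(f"Credit Agreement basis: {ev_credit:.1f}x")      # 27.4x
print(f"Reported adjusted basis: {ev_reported:.1f}x")   # 29.3x
print(f"Reported basis higher by: {relative_gap:.1%}")  # 7.1%
```

On these inputs the choice of definition alone moves EV/EBITDA by nearly two
turns. Because the numerator cancels, a debt/EBITDA ratio would also screen
about 7% higher on the reported figure, whatever debt balance is used.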
