# Setting up the knowledge-wiki quickstart

Follow these steps in order when the user asks you to set up or run
this quickstart. Confirm each step's output before moving to the next.

## 0. Check access

Everything runs on **Managed Agents** (beta): memory stores, agents, sessions
and dynamic workflows. It is enabled by default for API organizations, and the
SDK sends the beta headers itself. If `client.beta.memory_stores.create` or
`client.beta.agents.create` later returns a permission error, the user should
ask their organization's admin whether Managed Agents was turned off or the key
was restricted. Python 3.11 or later is required.
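
A minimal sketch of the interpreter check, if you want to confirm the Python
requirement before installing anything. The helper name `python_ok` is
hypothetical and not part of the quickstart; only the 3.11 minimum comes from
this step.

```python
import sys

MIN_PYTHON = (3, 11)  # the minimum version this step states


def python_ok(version_info=sys.version_info):
    """Hypothetical helper: True when (major, minor) is at least 3.11."""
    return tuple(version_info[:2]) >= MIN_PYTHON


if __name__ == "__main__":
    found = ".".join(str(part) for part in sys.version_info[:3])
    print(f"Python {found}:", "ok" if python_ok() else "too old, need 3.11 or later")
```

Comparing integer tuples matters here: as strings, `"3.9"` sorts after `"3.11"`
and would pass by mistake.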

## 1. Install dependencies

```bash
pip install -r requirements.txt
```

`requirements.txt` pins the `anthropic` Python SDK to `>=2.0.0,<3`. If the
environment already had an older version, confirm that the upgrade took effect:

```bash
python3 -c "import anthropic; print(anthropic.__version__)"
```

If that prints a version below 2.0, run `pip install -U "anthropic>=2.0.0,<3"`.
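
The same check can be scripted so that it covers both ends of the pin and the
case where nothing is installed. This is a rough sketch: `in_pinned_range` and
`sdk_status` are hypothetical names, and it assumes a plain release version, so
it looks at the major number only and does not handle pre-release suffixes.

```python
from importlib.metadata import PackageNotFoundError, version


def in_pinned_range(version_string):
    """Hypothetical helper for >=2.0.0,<3.

    Assumption: a plain release version, so the major number decides.
    """
    return int(version_string.split(".")[0]) == 2


def sdk_status():
    """Hypothetical helper: describe the SDK this interpreter sees."""
    try:
        installed = version("anthropic")
    except PackageNotFoundError:
        return "anthropic is not installed for this interpreter"
    if in_pinned_range(installed):
        return f"anthropic {installed}: ok"
    return f'anthropic {installed}: run pip install -U "anthropic>=2.0.0,<3"'


if __name__ == "__main__":
    print(sdk_status())
```

Run it with the interpreter the notebook's kernel uses, since the result
describes that environment only.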

## 2. Authentication and environment

The notebook constructs `Anthropic()` with no credential arguments, so the SDK
walks the standard credential chain and uses the first source it finds:
`ANTHROPIC_API_KEY`, then `ANTHROPIC_AUTH_TOKEN`, then the profile named by
`ANTHROPIC_PROFILE`, then Workload Identity Federation, then the active
`ant auth login` profile. Pick whichever the user's organization uses:

```bash
# Either an API key…
export ANTHROPIC_API_KEY=...

# …or an interactive login with the ant CLI, version 2.0 or later (ant --version prints it),
# which stores a profile the SDK finds on its own.
ant auth login
```

Do not set `ANTHROPIC_API_KEY` alongside a profile: the key comes first in the
chain, so a stale exported key silently shadows the profile. The key also wins
over `ANTHROPIC_AUTH_TOKEN` when both are set (the SDK logs a warning and uses
the key). `ant auth status` shows which credential source won.
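
The first-match order can be sketched as follows, to show why a leftover key
shadows everything else. This models the order described in this step and is
not the SDK's code: `credential_source` and its two flags are hypothetical.

```python
# Environment variables, in the order this step lists them.
ENV_ORDER = ("ANTHROPIC_API_KEY", "ANTHROPIC_AUTH_TOKEN", "ANTHROPIC_PROFILE")


def credential_source(env, has_federation=False, has_active_profile=False):
    """Hypothetical model of the chain: return the first source found, or None."""
    for name in ENV_ORDER:
        if name in env:
            return name
    if has_federation:  # stand-in for Workload Identity Federation being configured
        return "workload identity federation"
    if has_active_profile:  # stand-in for a completed `ant auth login`
        return "active profile"
    return None


# A stale exported key beats the profile the user just logged in with.
print(credential_source({"ANTHROPIC_API_KEY": "stale"}, has_active_profile=True))
# → ANTHROPIC_API_KEY
print(credential_source({}, has_active_profile=True))
# → active profile
```

For the real answer on the user's machine, trust `ant auth status` over this
model.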

One more variable is required, whichever credential source is used:

```bash
export EDGAR_USER_AGENT="your-name your-email"  # SEC policy
```

If `EDGAR_USER_AGENT` is missing, the scripts send a placeholder contact,
which SEC may throttle or refuse.
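
A small sketch of how such a contact string might reach EDGAR, assuming it is
sent as the HTTP `User-Agent` header (the variable's name suggests this; check
the fetch scripts to confirm). `edgar_request` and the URL are hypothetical.
Unlike the shipped scripts, this version raises an error instead of falling
back to a placeholder.

```python
import os
from urllib.request import Request


def edgar_request(url, env=os.environ):
    """Hypothetical helper: build (but do not send) a request carrying the contact."""
    contact = env.get("EDGAR_USER_AGENT", "").strip()
    if not contact:
        # Stricter than the shipped scripts, which send a placeholder contact.
        raise RuntimeError("set EDGAR_USER_AGENT to 'your-name your-email'")
    # Assumption: the contact travels in the User-Agent header.
    return Request(url, headers={"User-Agent": contact})


# Illustrative URL and contact; no network call is made.
req = edgar_request("https://www.sec.gov/", {"EDGAR_USER_AGENT": "your-name your-email"})
print(req.get_header("User-agent"))  # urllib stores header names capitalized this way
# → your-name your-email
```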

## 3. Pick a tier and set the cost expectation

Before fetching, tell the user what the recorded `core` run cost. For the other
tiers, say that no figure was recorded, and that the notebook prints an estimate
before the build and stops if the estimate is over budget.

| Tier | Docs | Use when |
|---|---|---|
| `core` (default) | 8 filings (annual reports, proxies, a 10-Q, the deal's 8-Ks), 2.8 MB of text | you want to follow the recorded run (23 min, ≈ $16 at list price on the default models); the demo questions and the measured comparison are written for it |
| `quickstart` | 8 short deal-window filings | you want a first look at the mechanics on short filings |
| `mini` | 26 smaller deal-window filings | you want more documents but less text than `core` |
| `standard` | 37 filings | you want the larger data room |
| `full` | all 42 deal-window filings | you want every filing in the deal window; it leaves out `core`'s FY2022 annual report |

Only `core` was recorded (Claude Haiku 5.5 for the agents that read, Claude
Sonnet 5.5 for the lead agent and the raw-documents baseline, thinking at the
platform's default). The user's cost will vary with model choice and with API
pricing at the time.

For any tier, the notebook prints its own list-price estimate for the chosen
corpus before the build (in the cell that creates the agents) and stops if the
estimate is over `BUDGET_USD`. The build session also carries that budget as a
cap: the platform stops new work there, to within one model request per working
agent.

Empty `data_room/docs` before fetching a different tier: the build reads
whatever is in the folder, and the fetch script stops if it finds another
tier's files there.
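
The two stop conditions in this step (an estimate over budget, and leftover
files from another tier) could look roughly like this. It is a sketch, not the
notebook's or the fetch script's code: both function names, the file names and
the $20 budget are hypothetical, and it assumes a tier can be described as a set
of expected file names.

```python
import tempfile
from pathlib import Path


def over_budget(estimate_usd, budget_usd):
    """Hypothetical pre-build gate: True when the estimate exceeds the budget."""
    return estimate_usd > budget_usd


def leftover_files(docs_dir, expected_names):
    """Hypothetical pre-fetch gate: files present that the chosen tier does not list."""
    docs = Path(docs_dir)
    if not docs.is_dir():
        return []  # nothing has been fetched yet
    return sorted(
        path.name
        for path in docs.iterdir()
        if path.is_file() and path.name not in expected_names
    )


# 16 is the recorded core figure; 20 is a made-up budget.
print(over_budget(16, 20))  # → False

# A temporary folder stands in for data_room/docs; the file names are made up.
with tempfile.TemporaryDirectory() as tmp:
    for name in ("this_tier.txt", "other_tier.txt"):
        (Path(tmp) / name).write_text("filing text")
    print(leftover_files(tmp, {"this_tier.txt"}))  # → ['other_tier.txt']
```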

## 4. Fetch the corpus

Run in this order (network required):

```bash
python3 fetch_data_room.py --tier=core    # or the tier chosen in step 3
python3 fetch_real_deck.py                # optional: 6 slides of a real board deck (~1 MB)
python3 make_analyst_docx.py              # optional: regenerates the Word note that ships in example_data/
```

All five manifests ship with the folder, so nothing else is needed before the
fetch. `build_manifest.py` is an optional refresh from EDGAR: it rewrites the
`quickstart`, `mini`, `standard` and `full` manifests (never `core`), so if you
run it at all, run it before `fetch_data_room.py`, not after.

Expected after the fetch: `data_room/docs/` contains one `.txt` file per
document in the chosen tier (8 files for `core`, about 2.8 MB; 8 for
`quickstart`; 26 for `mini`). The notebook's normalize step later adds the two
synthetic files, plus the deck if it was fetched.
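
One way to confirm the fetch is to count the `.txt` files against the tier table
in step 3. A minimal sketch, assuming it runs from the quickstart folder right
after the fetch and before the notebook's normalize step; `check_fetch` is a
hypothetical name.

```python
from pathlib import Path

# Document counts from the tier table in step 3.
EXPECTED = {"core": 8, "quickstart": 8, "mini": 26, "standard": 37, "full": 42}


def check_fetch(tier, docs_dir="data_room/docs"):
    """Hypothetical check: return (found, expected, total_bytes) for the .txt files.

    Assumption: the normalize step has not added its own files yet.
    """
    files = list(Path(docs_dir).glob("*.txt"))
    return len(files), EXPECTED[tier], sum(f.stat().st_size for f in files)


if __name__ == "__main__":
    found, expected, size = check_fetch("core")  # or the tier chosen in step 3
    print(f"{found} of {expected} files, {size / 1e6:.1f} MB")
```

`core` and `quickstart` both have 8 files, so the count alone cannot tell them
apart; the size (about 2.8 MB for `core`) helps.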

## 5. Open the notebook

```bash
jupyter lab distill_documents_into_knowledge_wiki.ipynb
```

Recommend that the user read `README.md` §"How it works" before running cells.
The pipeline has a few non-obvious steps: the schema seeded into the store, the
single message that states the goal and names the agents, the checks on what
ran, and the read-only analyst attach.

## Gotchas to warn about

- The build is one long cell ("Run the build") that prints each phase and
  thread as it starts; tell the user to kick it off and check back rather than
  watch it. If the kernel is interrupted, the cell's `finally` block asks the
  agent to stop the run, waits for it to end, then saves the records and
  archives the session; the wiki store keeps what was written. If the cell
  prints that a session was not archived, archive it by hand: an open run keeps
  spending until it reaches the budget.
- The message states the goal and names the agents; the lead agent writes the
  workflow. After the run, the notebook asks the lead agent to print the
  workflow it wrote and shows it beside the platform's records ("Check what
  ran"). The reprint is only the lead agent's account; if it disagrees with the
  records, the records win.
- Model choice: by default the agents that read (extractors, resolver,
  analyzers, organizer, analysts) run on `claude-haiku-5-5`, and the lead agent
  and the raw-documents baseline run on `claude-sonnet-5-5`. `COOKBOOK_MODEL`
  sets the model for every stage; `COOKBOOK_BUILD_MODEL` (extractors, resolver),
  `COOKBOOK_CONSOLIDATE_MODEL` (analyzers, organizer), `COOKBOOK_QUERY_MODEL`
  (analysts), `COOKBOOK_LEAD_MODEL` (the lead agent) and
  `COOKBOOK_BASELINE_MODEL` (the baseline in "What it costs") each override one
  stage. The extractors and analyzers read the whole corpus and account for most
  of the cost.
- Run records hold the documents' contents, so they never go into the
  repository. They go under the system's temporary directory
  (`/tmp/knowledge_wiki-<uid>/runs/`, readable only by the user), or under
  `COOKBOOK_RECORDS_DIR` if it is set.
- If the user hits a permission error on `client.beta.memory_stores.create`,
  see step 0.
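
The interrupt handling in the first gotcha follows a `try`/`finally` shape that
can be sketched as below. This is not the notebook's cell: `run_build` and every
callable passed to it are hypothetical stand-ins for the real session calls.

```python
def run_build(follow, stop, wait, save_records, archive):
    """Hypothetical outline: each argument is a zero-argument stand-in callable."""
    try:
        follow()  # watch phases and threads until the run ends or is interrupted
    finally:
        # On an interrupt: stop the run, wait for it to end, save the records, archive.
        try:
            stop()
            wait()
            save_records()
            archive()
        except Exception as exc:
            # An open run keeps spending, so report a failed cleanup loudly.
            print(f"session was not archived ({exc}); archive it by hand")


def interrupted():
    """Simulate the user interrupting the kernel."""
    raise KeyboardInterrupt


steps = []
try:
    run_build(
        interrupted,
        stop=lambda: steps.append("stop"),
        wait=lambda: steps.append("wait"),
        save_records=lambda: steps.append("save"),
        archive=lambda: steps.append("archive"),
    )
except KeyboardInterrupt:
    pass  # the interrupt still propagates once cleanup is done
print(steps)  # → ['stop', 'wait', 'save', 'archive']
```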

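The `COOKBOOK_*` settings in the gotchas list can be read as a small lookup,
sketched here so you can tell the user what a given environment would select.
The function and stage names are hypothetical. Two readings are assumptions to
check against the notebook: that a stage variable takes precedence over
`COOKBOOK_MODEL`, and that `COOKBOOK_RECORDS_DIR` is used as given.

```python
import tempfile
from pathlib import Path

# Hypothetical stage names mapped to (override variable, default model).
STAGES = {
    "build": ("COOKBOOK_BUILD_MODEL", "claude-haiku-5-5"),
    "consolidate": ("COOKBOOK_CONSOLIDATE_MODEL", "claude-haiku-5-5"),
    "query": ("COOKBOOK_QUERY_MODEL", "claude-haiku-5-5"),
    "lead": ("COOKBOOK_LEAD_MODEL", "claude-sonnet-5-5"),
    "baseline": ("COOKBOOK_BASELINE_MODEL", "claude-sonnet-5-5"),
}


def model_for(stage, env):
    """Assumed precedence: stage variable, then COOKBOOK_MODEL, then the default."""
    variable, default = STAGES[stage]
    return env.get(variable) or env.get("COOKBOOK_MODEL") or default


def records_dir(env, uid):
    """Return where run records would go; this does not create the directory."""
    override = env.get("COOKBOOK_RECORDS_DIR")
    if override:
        return Path(override)  # assumption: used as given
    return Path(tempfile.gettempdir()) / f"knowledge_wiki-{uid}" / "runs"


# One model everywhere except the analysts.
env = {"COOKBOOK_MODEL": "claude-sonnet-5-5", "COOKBOOK_QUERY_MODEL": "claude-haiku-5-5"}
print(model_for("build", env))  # → claude-sonnet-5-5
print(model_for("query", env))  # → claude-haiku-5-5
```

Pass `os.environ` as `env` (and `os.getuid()` as `uid` on Unix) to inspect the
current shell.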